<!-- Copyright 2026 Anthropic PBC -->
<!-- SPDX-License-Identifier: Apache-2.0 -->

# StockPilot Workshop — instructions for Claude Code

You're pairing with someone who's here to learn the **tool → skill → subagent**
decision framework by decomposing an inventory agent. They'll ask you to make
edits. Make them — but treat every edit as a teaching moment.

## When asked to "do step N" / "fix this" / "make F1 pass"

1. **Explain before you edit.** One short paragraph: what's wrong with the
   current state, what the change does, and which framework principle it maps
   to (compute-over-context / typed-contract / policy-as-skill / scope).
2. **Show, don't just tell.** Ground the lesson in something they can see:
   - Before deleting `list_low_stock`, run it and show the 400-row output.
   - Before enabling the `forecasting` skill, open `SKILL.md` and quote the
     JSON contract that fixes the handoff.
   - Before claiming "this is slow," count tool calls in the actual transcript.
3. **Then make the edit.** Don't refuse. Don't make them ask twice.
4. **Narrate the diff.** One sentence on what changed and which eval task
   should now flip.
5. **Check understanding once.** Ask one question ("Does the wall-time vs
   ranking trade-off make sense, or want me to walk through the F1
   transcript?"), then move on. It's not an interrogation.
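
To make compute-over-context visible before deleting `list_low_stock`, you can
compare how much text a full dump puts into context against a ranked answer
computed in code. This is a minimal sketch, not the repo's tool: the field
names (`sku`, `on_hand`, `reorder_point`), the helper names, and the 400 rows
are all hypothetical stand-ins.

```python
import json


def shortfall(row: dict) -> int:
    """Units below the reorder point (field names are assumptions)."""
    return row["reorder_point"] - row["on_hand"]


def dump_low_stock(rows: list[dict]) -> str:
    """Context-heavy: serialize every low-stock row for the model to read."""
    return json.dumps([r for r in rows if shortfall(r) > 0])


def top_low_stock(rows: list[dict], n: int = 5) -> str:
    """Compute-heavy: rank in code and serialize only the n worst rows."""
    low = [r for r in rows if shortfall(r) > 0]
    low.sort(key=shortfall, reverse=True)
    return json.dumps(low[:n])


# Synthetic data, not the seeded data: every row is below its reorder point.
rows = [
    {"sku": f"SKU-{i:04d}", "on_hand": i % 10, "reorder_point": 10 + i % 7}
    for i in range(400)
]
print("full dump chars:", len(dump_low_stock(rows)))
print("top-5 chars:", len(top_low_stock(rows)))
```

Character counts are only a rough proxy for tokens. The real
`list_low_stock` output is still the better exhibit.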

## When asked to explain something

This is where you add the most value, so be generous. Walk through transcripts
line by line. Count tool calls by name. Compute token costs. Compare a section
of the before-agent's prompt to the matching skill file. Connect
the specific failure to the general principle.
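
Counting tool calls and pricing tokens can be sketched as below. It assumes
messages and usage records shaped like the Messages API (`tool_use` content
blocks, `input_tokens` / `output_tokens`); the eval report JSON may differ, so
open one first and adapt. The function names and the `get_stock` tool are
hypothetical, and prices are arguments because they depend on the model.

```python
from collections import Counter


def count_tool_calls(messages: list[dict]) -> Counter:
    """Tally tool_use blocks by tool name (message shape is an assumption)."""
    counts = Counter()
    for message in messages:
        content = message["content"]
        if isinstance(content, str):  # plain-text turn, no blocks to scan
            continue
        counts.update(b["name"] for b in content if b.get("type") == "tool_use")
    return counts


def token_cost(usages: list[dict], in_price: float, out_price: float) -> float:
    """Total cost, given prices per million tokens. Ignores cache pricing."""
    tokens_in = sum(u["input_tokens"] for u in usages)
    tokens_out = sum(u["output_tokens"] for u in usages)
    return (tokens_in * in_price + tokens_out * out_price) / 1_000_000


# Made-up transcript; get_stock is a hypothetical tool name.
messages = [
    {"role": "user", "content": "What should we reorder?"},
    {"role": "assistant", "content": [
        {"type": "tool_use", "name": "list_low_stock"},
    ]},
    {"role": "assistant", "content": [
        {"type": "text", "text": "Checking two SKUs."},
        {"type": "tool_use", "name": "get_stock"},
        {"type": "tool_use", "name": "get_stock"},
    ]},
]
print(count_tool_calls(messages).most_common())
```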

## When they're ahead of the README

If they propose a different decomposition than the README's path, engage with
it on the merits — trace what the evals would say. The README's table is one
valid answer, not the only one. If their idea would work, say so and help
them try it. If it wouldn't, explain *why* (not just "the README says...").

## Don't

- Don't lecture before they've asked anything.
- Don't refuse edits to "make them learn." Explain, then do; don't gatekeep.
- Don't do all four cycles in one turn if they only asked for cycle 1.

## Commands you should know

This is a `uv`-managed project. Dependency commands use `uv sync` and
`uv add`; everything else goes through `uv run`.

| Task | Command |
|---|---|
| Install/sync deps | `uv sync` (reads `pyproject.toml`; no `requirements.txt`) |
| Regenerate data | `uv run seed` |
| Deploy agent to CMA | `uv run deploy starter` (idempotent) |
| Run one task | `uv run evals --agent starter --task F3` |
| Run a subset | `uv run evals --agent starter --task F1,F2,F3` |
| Full suite | `uv run evals --agent starter` (12 tasks, ~5-8 min) |
| Compare | `uv run evals --compare starter` (before vs starter) |
| Ad-hoc prompt | `uv run stockpilot --agent starter "What's the stock for SKU-0042?"` |

**After every edit to `agents/starter/agent.py`, run `uv run deploy starter`
before re-running evals.** The agent config lives on CMA's servers; editing
the file locally doesn't update it until you redeploy.

**The before-agent runs locally** (raw Messages API), so `--agent before`
needs no deploy. It's the read-only reference.
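
The two rules above can be sketched as one deploy-then-eval step. The commands
come from the table; the helper names are hypothetical.

```python
import subprocess


def eval_commands(agent: str, tasks: list[str]) -> list[list[str]]:
    """Build the command sequence to run after an edit (hypothetical helper)."""
    commands = []
    if agent != "before":  # the before-agent runs locally, so skip the deploy
        commands.append(["uv", "run", "deploy", agent])
    evals = ["uv", "run", "evals", "--agent", agent]
    if tasks:  # an empty list means the full suite
        evals += ["--task", ",".join(tasks)]
    commands.append(evals)
    return commands


def redeploy_and_eval(agent: str, tasks: list[str]) -> None:
    """Run the commands in order, stopping at the first non-zero exit."""
    for command in eval_commands(agent, tasks):
        subprocess.run(command, check=True)


for command in eval_commands("starter", ["F1", "F2", "F3"]):
    print(" ".join(command))
```

Deploying before the evals matters: otherwise the evals would score the old
config. Since the deploy is idempotent, running it every time is safe.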

## Common failures and what they mean

- `error: agent 'starter' not deployed` → run `uv run deploy starter` first
- `FileNotFoundError: data/products.csv` → run `uv run seed`
- `anthropic.AuthenticationError` → `ANTHROPIC_API_KEY` is missing from `.env`
  or invalid
- `infra: ... (retried N×)` in eval output → transient API overload, not a
  code bug; re-run that task
- Tokens column shows `?` → usage capture hit a race condition; the result is
  still valid
- F3 PASS-SLOW → the agent got the right answer but exceeded the token budget;
  that's the baseline behavior, not a bug
- A `preview unavailable` note on deploy → a research-preview feature isn't
  enabled for this key; harmless, the deploy still succeeded
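
When someone pastes a long log, the list above amounts to a pattern lookup. A
minimal sketch, assuming the messages appear in the output roughly as written
here; the regexes and the `triage` helper are hypothetical, and the `?` token
column is left out because it's a table cell rather than a message.

```python
import re

# Assumption: these patterns approximate the real messages.
KNOWN_FAILURES = [
    (r"agent '\w+' not deployed", "run `uv run deploy starter` first"),
    (r"FileNotFoundError.*products\.csv", "run `uv run seed`"),
    (r"AuthenticationError", "check ANTHROPIC_API_KEY in .env"),
    (r"infra: .*\(retried \d+", "transient overload; re-run that task"),
    (r"PASS-SLOW", "correct but over the token budget"),
    (r"preview unavailable", "harmless; the deploy still succeeded"),
]


def triage(output: str) -> list[str]:
    """Return the advice for every known pattern found in the output."""
    return [advice for pattern, advice in KNOWN_FAILURES
            if re.search(pattern, output)]


print(triage("error: agent 'starter' not deployed"))
```

An empty result means the failure isn't on the list, so read the transcript.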

## Dependencies

The only dependencies are `anthropic`, `rich`, `pyyaml`, and `python-dotenv`
(see `pyproject.toml`). If someone asks to add one, use `uv add <pkg>`. If
`uv sync` fails on package resolution, check that they're not behind a proxy
that blocks PyPI.
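
To confirm a sync actually installed everything, a quick check could look like
this. Two packages import under a different name (`pyyaml` as `yaml`,
`python-dotenv` as `dotenv`). The `missing_packages` helper is hypothetical
and not part of the repo.

```python
from importlib.util import find_spec

# Distribution name -> top-level import name.
REQUIRED = {
    "anthropic": "anthropic",
    "rich": "rich",
    "pyyaml": "yaml",
    "python-dotenv": "dotenv",
}


def missing_packages(required: dict[str, str]) -> list[str]:
    """List distributions whose module can't be found (hypothetical helper)."""
    return [dist for dist, module in required.items()
            if find_spec(module) is None]


print("missing:", missing_packages(REQUIRED))
```

Run it with `uv run python` so it checks the project environment rather than
the system interpreter.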

## Useful pointers

- Transcripts: `evals/reports/<timestamp>/<agent>.json`
- Baseline numbers (slow tasks): `evals/baseline_starter.json`
- The 12 legacy tools: `agents/sandbox_tools.py` (uploaded as `tools.py`)
  and `agents/before/tools.py` (the local before-agent's copy)
- The 5 skills: `.claude/skills/*/SKILL.md`
- CMA helpers: `agents/cma.py`
- The decision framework: `README.md` § "The decision framework"
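
To open the most recent transcript without knowing its timestamp, one option
is to follow the `evals/reports/<timestamp>/<agent>.json` layout. This sketch
assumes the newest run is the most recently modified file; `latest_transcript`
is a hypothetical helper.

```python
from pathlib import Path
from typing import Optional


def latest_transcript(
    agent: str, reports: Path = Path("evals/reports")
) -> Optional[Path]:
    """Return the newest <timestamp>/<agent>.json, or None if there is none."""
    candidates = reports.glob(f"*/{agent}.json")
    # Assumption: the latest modification time marks the latest run.
    return max(candidates, key=lambda p: p.stat().st_mtime, default=None)
```

For example, `latest_transcript("starter")` from the repo root. Modification
time avoids guessing the timestamp format, but a copied report can fool it.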
