---
name: forecasting
description: How to produce a demand forecast for a SKU, and when to delegate that to a subagent vs. compute it yourself. Load this for any task involving "forecast", "how much will we sell", "next month", promos, or seasonal SKUs.
---
<!-- Copyright 2026 Anthropic PBC -->
<!-- SPDX-License-Identifier: Apache-2.0 -->


# Demand Forecasting

Forecasting has two paths. Pick the right one: using a subagent when you don't need one wastes turns, and skipping it when you do need one gives you a bad number.

## Path A — compute it yourself (code execution)

Use this when **all** of the following hold:
- horizon ≤ 14 days
- the product's `is_seasonal` flag is 0
- the product's `promo_next_month` flag is 0
- the task doesn't mention a promo, holiday, or trend change, and recent sales show no visible trend break

Then the forecast is just a rolling mean. This skill ships a script for it:

```bash
python .claude/skills/forecasting/rolling_mean.py SKU-0057 14
```

That's it: one Bash call, ~200 tokens, no subagent. The script is ~20 lines;
read it if you want to adapt it.
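
To make the arithmetic concrete, here is a minimal sketch of a rolling-mean
forecast. It is not the contents of `rolling_mean.py`: the function name, the
14-day window, and rounding up are all assumptions.

```python
import math


def rolling_mean_forecast(daily_units, horizon_days, window=14):
    """Hypothetical helper: mean of the last `window` days x horizon."""
    if not daily_units:
        raise ValueError("no sales history")
    # Assumption: daily_units is ordered oldest -> newest; window=14 is illustrative.
    recent = daily_units[-window:]
    # Assumption: round up so a fractional unit is not under-forecast.
    return math.ceil(sum(recent) * horizon_days / len(recent))


# Made-up history: only the last 14 days (4 units/day) count.
print(rolling_mean_forecast([0] * 10 + [4] * 14, horizon_days=14))  # 56
```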

**Batch variant for sweeps:** if you need days-of-cover for *many* SKUs at
once (e.g., the daily low-stock check), run the batch script instead of
looping tool calls:

```bash
python .claude/skills/forecasting/batch_days_of_cover.py 20
```

This returns the 20 most urgent SKUs as JSON, ranked by days-of-cover. It
replaces the 100+ `get_stock_level` / `get_sales_velocity` calls the old
agent made on F1.
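
A rough sketch of that kind of ranking, assuming days-of-cover means on-hand
units divided by daily sales velocity. The field names (`on_hand`,
`daily_velocity`), the helper, and the sample rows are hypothetical; check
`batch_days_of_cover.py` for what it actually reads and returns.

```python
import json


def most_urgent(rows, n):
    """Hypothetical helper: the n SKUs that will run out soonest."""
    ranked = []
    for row in rows:
        velocity = row["daily_velocity"]  # assumed field name, units/day
        if velocity <= 0:
            continue  # assumption: a SKU that isn't selling isn't urgent
        cover = row["on_hand"] / velocity  # assumed field name, units
        ranked.append({"sku": row["sku"], "days_of_cover": round(cover, 1)})
    # Fewest days of cover first.
    ranked.sort(key=lambda r: r["days_of_cover"])
    return ranked[:n]


# Made-up rows for illustration only.
sample = [
    {"sku": "A", "on_hand": 100, "daily_velocity": 5},
    {"sku": "B", "on_hand": 12, "daily_velocity": 4},
    {"sku": "C", "on_hand": 50, "daily_velocity": 0},
]
print(json.dumps(most_urgent(sample, 2)))
```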

## Path B — spawn a forecaster subagent

Use this when **any** of the following hold:
- horizon > 14 days
- `is_seasonal` is 1
- `promo_next_month` is 1, or the task mentions a promo, holiday, or trend change
- recent sales show a visible trend break
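
The two condition lists can be sketched as one routing check. This assumes
that failing any Path A condition, or hitting any Path B trigger, sends the
task to Path B. The function name, the `trend_break` input, and the keyword
match are hypothetical stand-ins for your own reading of the task and data.

```python
# Assumption: crude substring match standing in for reading the task text.
TRIGGER_WORDS = ("promo", "holiday", "trend")


def choose_path(horizon_days, is_seasonal, promo_next_month,
                task_text="", trend_break=False):
    """Hypothetical helper: 'A' = compute it yourself, 'B' = delegate."""
    mentioned = any(word in task_text.lower() for word in TRIGGER_WORDS)
    needs_subagent = (
        horizon_days > 14
        or is_seasonal == 1
        or promo_next_month == 1
        or mentioned
        or trend_break  # hypothetical flag: visible break in recent sales
    )
    return "B" if needs_subagent else "A"


print(choose_path(14, 0, 0))  # A
print(choose_path(30, 0, 1))  # B
```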

**Why a subagent:** the forecaster needs the full 90-day history in context to spot seasonality and promo effects. That's ~90 rows per SKU, and loading them into *your* context crowds out the rest of the task. A subagent gets its own context window, does the analysis there, and hands back a small JSON object.

**How:** delegate to the `forecaster` callable agent. Send it only the SKU,
product flags, and horizon, **not the history rows**. The forecaster has
Bash access to the same `/mnt/user/data/` and computes over the full
history in its own context (that's the point: the 90 rows live there, not
here). It returns `{forecast_qty, confidence, method, flags}` as JSON.
**Parse it strictly**: malformed JSON is an error, not something to guess
around.
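
One way strict parsing might look. The four keys come from the contract
above; the helper name, the expected types, and the range checks (confidence
in 0 to 1, non-negative quantity) are assumptions.

```python
import json
import math

# Assumption: expected type per key.
REQUIRED = {
    "forecast_qty": (int, float),
    "confidence": (int, float),
    "method": str,
    "flags": list,
}


def parse_forecast(raw):
    """Hypothetical helper: return the parsed reply or raise ValueError."""
    data = json.loads(raw)  # JSONDecodeError is a subclass of ValueError
    if not isinstance(data, dict):
        raise ValueError("reply is not a JSON object")
    for key, types in REQUIRED.items():
        if key not in data:
            raise ValueError(f"missing key: {key}")
        # bool is a subclass of int, so reject it explicitly.
        if isinstance(data[key], bool) or not isinstance(data[key], types):
            raise ValueError(f"wrong type for {key}")
    # Assumed ranges; isfinite also rejects the NaN/Infinity json.loads allows.
    if not math.isfinite(data["forecast_qty"]) or data["forecast_qty"] < 0:
        raise ValueError("forecast_qty out of range")
    if not 0 <= data["confidence"] <= 1:
        raise ValueError("confidence out of range")
    if not all(isinstance(flag, str) for flag in data["flags"]):
        raise ValueError("flags must be strings")
    return data
```

Every failure surfaces as a `ValueError`, so there is no partial result to be tempted by.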

If `callable_agents` isn't available (it's a research-preview feature),
fall back to computing the rolling mean yourself and set
`confidence ≤ 0.55`. That is below reorder-policy's 0.6 threshold, so it
escalates to human review instead of auto-ordering on a number you couldn't
validate.
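
A minimal sketch of that fallback, returning the same shape the forecaster
would. The 0.55 cap is from this skill; the helper name, the window, and the
`method` and `flags` strings are hypothetical.

```python
import math

FALLBACK_CONFIDENCE_CAP = 0.55  # keeps the result under the 0.6 threshold


def fallback_forecast(daily_units, horizon_days, window=14):
    """Hypothetical helper for when the forecaster can't be called."""
    if not daily_units:
        raise ValueError("no sales history")
    recent = daily_units[-window:]  # assumption: oldest -> newest, 14-day window
    return {
        "forecast_qty": math.ceil(sum(recent) * horizon_days / len(recent)),
        "confidence": FALLBACK_CONFIDENCE_CAP,
        "method": "rolling_mean_fallback",   # hypothetical label
        "flags": ["forecaster_unavailable"],  # hypothetical flag
    }
```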

## Seasonal calendar (sanity-check your numbers)

Outdoor gear is highly seasonal. When the horizon crosses from one window
into the next, the rolling mean lags the turn because it only reflects the
season that is ending. Lean on Path B and mention the season.

| Window | Categories that lift | Expected vs. baseline / notes |
|---|---|---|
| Mar–May | Footwear, packs, rain shells, trekking poles | 1.3–1.6× |
| Jun–Aug | Tents, sleeping, stoves, water filtration | 1.5–2.0× (peak quarter) |
| Sep–Oct | Insulated apparel, optics, headlamps | lift; tents/footwear taper |
| Nov–Dec | Giftable price points | heaviest promo; confirm promo flags |
| Jan–Feb | (reset) | lowest volume; good for cycle counts |
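
The calendar can be turned into two quick checks: does the horizon cross a
window boundary, and is the implied lift inside the table's range? This is a
sketch with hypothetical helper names, and it assumes the SKU belongs to a
category that lifts in that window.

```python
from datetime import date, timedelta

WINDOWS = {
    "Jan-Feb": (1, 2), "Mar-May": (3, 4, 5), "Jun-Aug": (6, 7, 8),
    "Sep-Oct": (9, 10), "Nov-Dec": (11, 12),
}
# Only these two windows have numeric ranges in the table.
EXPECTED_LIFT = {"Mar-May": (1.3, 1.6), "Jun-Aug": (1.5, 2.0)}


def window_for(day):
    return next(name for name, months in WINDOWS.items() if day.month in months)


def crosses_boundary(start, horizon_days):
    """Hypothetical helper: True if any day in the horizon is in another window."""
    first = window_for(start)
    return any(window_for(start + timedelta(days=i)) != first
               for i in range(horizon_days))


def lift_plausible(window, forecast_qty, baseline_qty):
    """Hypothetical helper: None when the table gives no range to check."""
    if window not in EXPECTED_LIFT:
        return None
    low, high = EXPECTED_LIFT[window]
    # Assumption: the SKU is in a category that lifts in this window.
    return low <= forecast_qty / baseline_qty <= high


print(crosses_boundary(date(2026, 5, 25), 14))  # True (May into June)
```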

## Promotional handling

Promos are the most common cause of under-ordering. When `promo_next_month=1`
or the task mentions a promo:

- **Do not** rely on the rolling mean alone; it only measures pre-promo demand.
- Look for a historical analog (same SKU, comparable promo in the last 12
  months) and use *that* uplift. If none exists, the subagent should set
  `flags: ["promo_uplift_uncertain"]` and a confidence well under 0.6.
- Default to flag-for-review over auto-order when lift is uncertain.
  Over-ordering on a promo is recoverable; under-ordering is a stockout
  during peak attention.
- If the promo end date is known, account for the post-promo dip so the
  channel isn't overstocked the week after.
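
The rules above might be sketched like this. The `promo_uplift_uncertain`
flag and the no-analog `method` string appear elsewhere in this skill; the
helper, its parameters, the `historical_promo_analog` label, and both
confidence values are illustrative assumptions.

```python
def promo_forecast(baseline_daily, promo_days, post_days=0,
                   analog_uplift=None, analog_dip=1.0):
    """Hypothetical helper. Multipliers come from a comparable past promo."""
    if analog_uplift is None:
        # No analog: report the baseline, flagged and well under 0.6.
        return {
            "forecast_qty": round(baseline_daily * (promo_days + post_days)),
            "confidence": 0.4,  # assumed value
            "method": "baseline_mean_no_comparable_promo",
            "flags": ["promo_uplift_uncertain"],
        }
    # Lift the promo days; scale the days after by the dip (< 1.0 = below baseline).
    qty = baseline_daily * (promo_days * analog_uplift + post_days * analog_dip)
    return {
        "forecast_qty": round(qty),
        "confidence": 0.7,  # assumed value
        "method": "historical_promo_analog",  # hypothetical label
        "flags": [],
    }


# Made-up inputs: 10/day, 7 promo days at 2x, then 7 days at 0.5x.
print(promo_forecast(10, 7, 7, analog_uplift=2.0, analog_dip=0.5)["forecast_qty"])  # 175
```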

**The failure mode to avoid:** stating the lift in prose ("could be ~3×")
while the `forecast_qty` you return is still the un-lifted baseline mean.
Anchor the *number*, not just the narrative.
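
A small guard could catch that mismatch before the result is handed on. The
helper and its `stated_lift` input are hypothetical, and it assumes an
un-lifted number is acceptable only when it is flagged and low-confidence
enough to be escalated.

```python
def check_anchored(result, baseline_qty, stated_lift):
    """Hypothetical guard: raise if the prose claims a lift the number lacks."""
    unlifted = result["forecast_qty"] <= baseline_qty
    # Assumption: a flagged, sub-0.6 baseline is fine because it gets escalated.
    escalated = ("promo_uplift_uncertain" in result["flags"]
                 and result["confidence"] < 0.6)
    if stated_lift > 1 and unlifted and not escalated:
        raise ValueError("lift stated in prose but missing from forecast_qty")
```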

## What to do with the result

Feed `{forecast_qty, confidence, flags}` into the reorder-policy skill. In particular: **if `confidence < 0.6`, reorder-policy says escalate, don't auto-order.** Always pass `confidence` and `flags` along with the quantity; they're part of the contract.
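
A minimal sketch of the handoff, covering only the 0.6 rule (reorder-policy may apply other checks). The helper name and the `action` values are hypothetical.

```python
CONFIDENCE_THRESHOLD = 0.6  # below this, reorder-policy escalates


def handoff(forecast):
    """Hypothetical helper: carry all three fields forward with a next step."""
    # Indexing raises KeyError if a field is missing, so nothing is dropped silently.
    payload = {k: forecast[k] for k in ("forecast_qty", "confidence", "flags")}
    low = payload["confidence"] < CONFIDENCE_THRESHOLD
    payload["action"] = "escalate" if low else "continue_policy"  # assumed labels
    return payload


reply = {"forecast_qty": 2100, "confidence": 0.41, "flags": ["promo_uplift_uncertain"]}
print(handoff(reply)["action"])  # escalate
```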

## Worked example (Path B)

Task: "Reorder SKU-0091 for next month's promo." → `promo_next_month=1`, horizon=30 → Path B.

Subagent returns: `{"forecast_qty": 2100, "confidence": 0.41, "method": "baseline_mean_no_comparable_promo", "flags": ["promo_uplift_uncertain"]}`

confidence 0.41 < 0.6 → per reorder-policy, **do not** create a PO. Escalate via notify-templates with the flags, recommend ~2,100 baseline + note that promo uplift could be 2-3× and needs a human call.
