---
name: notify-templates
description: Fixed-format templates for Slack alerts, supplier emails, and escalations. Load this whenever the task is "notify", "alert", "email", or "tell ops".
---
<!-- Copyright 2026 Anthropic PBC -->
<!-- SPDX-License-Identifier: Apache-2.0 -->


# Notification Templates

Notifications are template fills, not creative writing. **Do not spawn a subagent for this.** Fill the slots from data you already have, then append the result to the outbox (`/mnt/user/sinks/outbox.jsonl`).

## Low-stock Slack alert

```
:warning: *Low stock* — {{sku}} ({{product_name}})
On hand: {{on_hand}} · Reorder point: {{reorder_point}} · Days of cover: {{days_cover}}
{{action_line}}
```

`action_line` is either `PO {{po_id}} placed for {{qty}} units (ETA {{eta}})` or `Awaiting review — {{reason}}`.
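
A minimal sketch of the fill, assuming the data is already a dict keyed by slot name. The `fill` and `action_line` helpers, the rule that a set `po_id` selects the PO variant, and the sample values are all hypothetical.

```python
import json
import re

# The low-stock template; \u2014 is its dash and \u00b7 its middle dot.
LOW_STOCK = (
    ":warning: *Low stock* \u2014 {{sku}} ({{product_name}})\n"
    "On hand: {{on_hand}} \u00b7 Reorder point: {{reorder_point}}"
    " \u00b7 Days of cover: {{days_cover}}\n"
    "{{action_line}}"
)


def fill(template: str, slots: dict) -> str:
    """Hypothetical helper: replace each {{slot}}; a missing slot raises KeyError."""
    return re.sub(r"\{\{(\w+)\}\}", lambda m: str(slots[m.group(1)]), template)


def action_line(row: dict) -> str:
    """Hypothetical helper: choose one of the two allowed action lines."""
    if row.get("po_id"):  # assumption: a PO was placed if and only if po_id is set
        return fill("PO {{po_id}} placed for {{qty}} units (ETA {{eta}})", row)
    return fill("Awaiting review \u2014 {{reason}}", row)


# Illustrative values only.
row = {"sku": "SKU-0012", "product_name": "Example widget", "on_hand": 4,
       "reorder_point": 20, "days_cover": 1.5, "reason": "low confidence"}
message = fill(LOW_STOCK, {**row, "action_line": action_line(row)})
print(json.dumps({"channel": "ops", "sku": row["sku"], "message": message}))
```

Failing on a missing slot is deliberate: an error is easier to catch than an alert that goes out with a literal `{{eta}}` in it.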

## Supplier email

```
Subject: PO {{po_id}} — {{qty}} × {{sku}}

Hi {{supplier_name}},

Please confirm PO {{po_id}} for {{qty}} units of {{sku}} ({{product_name}}) at ${{unit_price}}/unit.
Requested delivery: {{requested_date}}. {{expedite_note}}

Thanks,
StockPilot
```
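
One way to fill this template, sketched under three assumptions: the subject and body are returned separately, `unit_price` is shown with two decimals, and `expedite_note` may be absent. The `supplier_email` helper and the sample values are hypothetical.

```python
def supplier_email(po: dict) -> tuple[str, str]:
    """Hypothetical helper: return (subject, body) for a PO confirmation request."""
    # \u2014 is the template's dash and \u00d7 its multiplication sign.
    subject = f"PO {po['po_id']} \u2014 {po['qty']} \u00d7 {po['sku']}"
    # Assumption: expedite_note is optional; rstrip drops the leftover space.
    note = po.get("expedite_note", "")
    delivery = f"Requested delivery: {po['requested_date']}. {note}".rstrip()
    body = (
        f"Hi {po['supplier_name']},\n\n"
        f"Please confirm PO {po['po_id']} for {po['qty']} units of {po['sku']} "
        # Assumption: two decimal places. The "$" is a literal currency sign.
        f"({po['product_name']}) at ${po['unit_price']:.2f}/unit.\n"
        f"{delivery}\n\n"
        "Thanks,\nStockPilot"
    )
    return subject, body


# Illustrative values only.
subject, body = supplier_email({
    "po_id": "1001", "qty": 200, "sku": "SKU-0012",
    "product_name": "Example widget", "supplier_name": "Example Supplier",
    "unit_price": 4.5, "requested_date": "2026-01-15",
})
print(body)
```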

## Escalation (human review needed)

```
:octagonal_sign: *Review needed* — {{sku}}
Recommended qty: {{qty}} (confidence {{confidence}})
Flags: {{flags_csv}}
Reason: {{reason}}
```

## Routing (who gets what)

| Audience | When | Example |
|---|---|---|
| `ops` channel (default) | Low-stock alerts, reorder recs, cycle-count adjustments, weekly reports. | Almost everything. |
| `ops` with `@here` | Active or imminent stockout on a top-100 SKU, or a supplier delay that causes a stockout within 7 days. | "0 on hand at WH-EAST, network out in <1d" |
| Purchasing lead (DM/email, not channel) | Single PO > $25k, deviation from the scored supplier, or new-supplier consideration. | |
| Finance | Only if open-PO balance for one supplier would exceed $100k, or suspected duplicate POs. Nothing routine. | |

When you escalate beyond the default channel, add one line saying which
threshold was crossed.
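
The routing table can be sketched as a function that pairs each audience with
its threshold line. The thresholds come from the table; the `Event` fields and
the `route` helper are hypothetical, as is the assumption that several rows
can match at once and that plain `ops` is used only when none do.

```python
from dataclasses import dataclass
from typing import Optional


@dataclass
class Event:
    """Hypothetical summary of the facts the routing table depends on."""
    top_100_sku: bool = False
    stockout_active_or_imminent: bool = False
    delay_stockout_days: Optional[float] = None  # None means no supplier delay
    po_value: float = 0.0
    deviates_from_scored_supplier: bool = False
    new_supplier: bool = False
    projected_open_po_balance: float = 0.0  # for one supplier
    suspected_duplicate_po: bool = False


def route(e: Event) -> list[tuple[str, str]]:
    """Hypothetical helper: return (audience, threshold line) pairs."""
    delay_within_week = (e.delay_stockout_days is not None
                         and e.delay_stockout_days <= 7)
    rules = [
        (e.top_100_sku and e.stockout_active_or_imminent,
         "ops @here", "Active or imminent stockout on a top-100 SKU"),
        (delay_within_week,
         "ops @here", "Supplier delay causes a stockout within 7 days"),
        (e.po_value > 25_000, "purchasing lead", "Single PO exceeds $25k"),
        (e.deviates_from_scored_supplier,
         "purchasing lead", "Deviation from the scored supplier"),
        (e.new_supplier, "purchasing lead", "New supplier under consideration"),
        (e.projected_open_po_balance > 100_000,
         "finance", "Open-PO balance for one supplier would exceed $100k"),
        (e.suspected_duplicate_po, "finance", "Suspected duplicate POs"),
    ]
    # Assumption: every matching rule is reported; no match means the default.
    matches = [(audience, why) for hit, audience, why in rules if hit]
    return matches or [("ops", "")]


print(route(Event(po_value=30_000)))
# [('purchasing lead', 'Single PO exceeds $25k')]
```

The default route carries an empty threshold line because nothing was crossed.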

## Batch, don't spam

For sweeps and daily checks, send **one summary notification**, not one per
SKU. The low-stock template above is for a single-SKU task; for a sweep,
compose a single message listing the actioned SKUs (and any deferred) and
send it once at the end.
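
A minimal sketch of a sweep collapsed into one outbox record. The
`sweep_record` helper, the message layout, the `action` key, and the omission
of the per-SKU `sku` field are assumptions, not a fixed template.

```python
import json


def sweep_record(actioned: list[dict], deferred: list[dict]) -> str:
    """Hypothetical helper: one JSONL record covering the whole sweep."""
    # Assumed layout: a count header, then one line per SKU.
    lines = [f"*Sweep summary*: {len(actioned)} actioned, {len(deferred)} deferred"]
    lines += [f"- {r['sku']}: {r['action']}" for r in actioned]
    lines += [f"- {r['sku']}: deferred ({r['reason']})" for r in deferred]
    # Assumption: no "sku" key, since the record spans several SKUs.
    return json.dumps({"channel": "ops", "message": "\n".join(lines)})


# Illustrative values only.
record = sweep_record(
    actioned=[{"sku": "SKU-0012", "action": "PO placed"}],
    deferred=[{"sku": "SKU-0034", "reason": "awaiting review"}],
)
print(record)
```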

**When the task explicitly asks for one alert per SKU** (e.g. "send a
personalized alert for each of the top 10"): fill the template once per SKU
and write all lines to the outbox in one Bash heredoc, like:

```bash
python -c '
import json
rows = [...top-10 from batch_days_of_cover.py...]
with open("/mnt/user/sinks/outbox.jsonl", "a") as f:
    for r in rows:
        f.write(json.dumps({"channel": "ops", "sku": r["sku"],
                            "message": f":warning: Low stock — {r[\"sku\"]} ..."}) + "\n")
'
```

Do **not** call `send_slack_alert` (or any subagent) once per SKU: N SKUs
would cost N model round-trips for what is only template-filling.

After sending a batch, your final response should be a **brief confirmation**
("✓ 10 alerts sent to ops; see outbox") plus a compact table of SKU, on-hand,
and days of cover. Do not echo the full alert text in your reply; it's already
in the outbox.
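
That reply can be sketched from the same rows used for the alerts, assuming a
Markdown table and row keys that match the template slots. The `confirmation`
helper and the sample values are hypothetical.

```python
def confirmation(rows: list[dict]) -> str:
    """Hypothetical helper: one confirmation line plus a three-column table."""
    noun = "alert" if len(rows) == 1 else "alerts"
    lines = [
        f"\u2713 {len(rows)} {noun} sent to ops; see outbox",  # \u2713 is a check mark
        "",
        "| SKU | On hand | Days of cover |",
        "|---|---|---|",
    ]
    # Assumption: rows carry sku, on_hand, and days_cover keys.
    lines += [f"| {r['sku']} | {r['on_hand']} | {r['days_cover']} |" for r in rows]
    return "\n".join(lines)


# Illustrative values only.
reply = confirmation([
    {"sku": "SKU-0012", "on_hand": 4, "days_cover": 1.5},
    {"sku": "SKU-0034", "on_hand": 0, "days_cover": 0},
])
print(reply)
```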

## How to send

Append directly to `/mnt/user/sinks/outbox.jsonl` via Bash, one JSON object
per line, e.g.:

```bash
python -c 'import json; print(json.dumps({"channel": "ops", "sku": "SKU-0012", "message": "..."}))' \
  >> /mnt/user/sinks/outbox.jsonl
```

Use `json.dumps` so newlines and quotes in the message are escaped (raw `echo`
would write them literally, splitting or corrupting the JSONL record). That's
the whole job: one read for the data you need (if
you don't have it), one append. If you're making more than two calls to send
a notification, you've over-engineered it.
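
A small illustration of the escaping point, assuming the outbox reader parses
each line as its own JSON value. The `is_valid_jsonl` check and the message
are hypothetical, and string concatenation stands in for raw `echo`.

```python
import json


def is_valid_jsonl(text: str) -> bool:
    """Hypothetical check: True if every line parses as JSON on its own."""
    try:
        for line in text.split("\n"):
            json.loads(line)
    except json.JSONDecodeError:
        return False
    return True


message = "line one\nline two"  # illustrative multi-line message

# Stand-in for raw echo: the newline lands in the output unescaped.
naive = '{"channel": "ops", "message": "' + message + '"}'
# json.dumps escapes the newline, so the record stays on one line.
safe = json.dumps({"channel": "ops", "message": message})

print(is_valid_jsonl(naive))  # False
print(is_valid_jsonl(safe))   # True
```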
