---
name: reorder-policy
description: How to decide whether and how much to reorder a SKU. Load this whenever a task involves reorder recommendations, purchase orders, or "should we restock" questions.
---
<!-- Copyright 2026 Anthropic PBC -->
<!-- SPDX-License-Identifier: Apache-2.0 -->


# Reorder Policy

This skill encodes StockPilot's reorder rules. Use it whenever you need to decide **whether** to reorder a SKU and **how many units** to order.

## Inputs you need

| Value | Where to get it |
|---|---|
| `on_hand` | Latest row per warehouse for the SKU in `/mnt/user/data/stock_levels.csv` (sum across warehouses unless the task is warehouse-specific) |
| `reorder_point` | `/mnt/user/data/products.csv` |
| `avg_daily_sales` | Mean of `units_sold` over the last 14 days in `/mnt/user/data/sales_history.csv` |
| `lead_time_days` | From the chosen supplier (see the supplier-selection skill) |
| `forecast_qty`, `confidence`, `flags` | From the forecasting skill, **only if** the task looks forward more than 14 days or mentions a promo/season |

## Decision rules

1. **Do we reorder at all?** Reorder if `on_hand < reorder_point`. If `on_hand ≥ reorder_point`, the answer is "no reorder needed" — stop here.

2. **How much?** The target order quantity is **30 days of cover** plus safety stock, minus what's already on hand:

   ```
   safety_stock = 1.5 × avg_daily_sales × lead_time_days
   order_qty    = (avg_daily_sales × 30) + safety_stock − on_hand
   ```

   Round `order_qty` up to the next multiple of the supplier's `min_order_qty`.

3. **Confidence guard.** If you obtained a forecast and `confidence < 0.6`, **do not place a PO automatically.** Instead:
   - Write an escalation to `/mnt/user/sinks/outbox.jsonl` using the notify-templates skill (escalation template), including the `flags` from the forecast.
   - In your final answer, state the recommended quantity and that it requires human review, with the reason.

4. **Expedite?** If `on_hand / avg_daily_sales < lead_time_days` (you'll stock out before the order arrives), pick the supplier with the shortest lead time even if it's not the cheapest, and mark the PO as expedited (`"expedite": true`).
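
The four rules can be sketched as a single function. The name `decide_reorder` and the `needs_review` key are hypothetical. Two edge cases the rules don't spell out are handled by assumption: a negative quantity is clamped to zero, and zero sales never triggers an expedite.

```python
import math


def decide_reorder(on_hand, reorder_point, avg_daily_sales,
                   lead_time_days, min_order_qty, confidence=None):
    """Hypothetical helper applying rules 1-4 for one SKU and supplier."""
    # Rule 1: at or above the reorder point, stop.
    if on_hand >= reorder_point:
        return {"reorder": False, "qty": 0, "expedite": False, "needs_review": False}

    # Rule 2: 30 days of cover plus safety stock, minus stock on hand.
    safety_stock = 1.5 * avg_daily_sales * lead_time_days
    raw_qty = avg_daily_sales * 30 + safety_stock - on_hand
    # round() stops float noise from pushing an exact multiple up one batch.
    # Assumption: a negative need is clamped to zero batches.
    batches = max(0, math.ceil(round(raw_qty, 6) / min_order_qty))
    qty = batches * min_order_qty

    # Rule 3: a low-confidence forecast means escalate, not auto-order.
    needs_review = confidence is not None and confidence < 0.6

    # Rule 4: days of cover shorter than the lead time.
    # Assumption: with zero sales there is no stockout risk.
    expedite = avg_daily_sales > 0 and on_hand / avg_daily_sales < lead_time_days

    return {"reorder": True, "qty": qty, "expedite": expedite, "needs_review": needs_review}


print(decide_reorder(38, 120, 18.2, 7, 50))
# {'reorder': True, 'qty': 700, 'expedite': True, 'needs_review': False}
```

If expediting switches you to a different supplier, `lead_time_days` and `min_order_qty` may change, so it is likely worth rerunning the calculation with the new values.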

## Worked example

SKU-0057: `on_hand = 38`, `reorder_point = 120`, `avg_daily_sales = 18.2`, chosen supplier `lead_time_days = 7`, `min_order_qty = 50`.

- 38 < 120 → reorder.
- safety_stock = 1.5 × 18.2 × 7 = **191.1**
- order_qty = (18.2 × 30) + 191.1 − 38 = 546 + 191.1 − 38 = **699.1** → round up to the next multiple of 50 → **700**
- 38 / 18.2 = 2.1 days of cover, lead time is 7 → **expedite**.

## Prioritization (when many SKUs are at risk)

Sort by tier, then by `days_of_cover` (`on_hand / avg_daily_sales`) ascending within a tier:

1. **Stockouts** — `on_hand = 0` at any warehouse. Always first.
2. **Will stock out before PO arrives** — `days_of_cover < lead_time_days`. Expedite or transfer.
3. **High-velocity below reorder** — top-100 sellers below reorder point.
4. **Routine replenishment** — everything else below reorder point.
5. **Trending toward reorder** — note only, no action.

If you can't act on every SKU in one pass, say how many you handled, how many
remain, and list the remaining SKU IDs so the next run picks them up.
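
One way to express this ordering, as a sketch. `SkuStatus`, `tier`, `prioritize`,
and the `limit` parameter are hypothetical. It assumes the input is already the
at-risk set, so anything not matching tiers 1-4 is treated as tier 5.

```python
import math
from dataclasses import dataclass


@dataclass
class SkuStatus:  # hypothetical record
    sku: str
    on_hand_by_warehouse: dict
    reorder_point: int
    avg_daily_sales: float
    lead_time_days: int
    top_100_seller: bool

    @property
    def on_hand(self):
        return sum(self.on_hand_by_warehouse.values())

    @property
    def days_of_cover(self):
        # Assumption: zero sales means unlimited cover.
        if self.avg_daily_sales <= 0:
            return math.inf
        return self.on_hand / self.avg_daily_sales


def tier(s):
    """Return the first matching tier, 1 (most urgent) to 5."""
    if any(qty == 0 for qty in s.on_hand_by_warehouse.values()):
        return 1
    if s.days_of_cover < s.lead_time_days:
        return 2
    if s.on_hand < s.reorder_point:
        return 3 if s.top_100_seller else 4
    return 5  # assumption: the rest are trending toward reorder


def prioritize(skus, limit):
    """Return (SKUs to handle now, IDs left for the next run)."""
    ranked = sorted(skus, key=lambda s: (tier(s), s.days_of_cover))
    actionable = [s for s in ranked if tier(s) < 5]  # tier 5 is note-only
    return actionable[:limit], [s.sku for s in actionable[limit:]]
```

The second return value is the list of remaining SKU IDs to report.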

## Transfer vs reorder

When one warehouse is low and another has surplus:

- **Transfer** when the surplus warehouse has >30 days of cover for itself, the
  3–5 day transfer beats the best supplier lead time, and the qty needed is
  ≲200 units. WH-CENTRAL is the default source.
- **Reorder** when no warehouse has surplus, the qty is large, or the supplier
  lead time is comparable to the transfer time anyway.
- **Both** when the shortage is urgent and large: transfer a bridge qty now and
  place a PO for the remainder.

State which path you chose and why.
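
A rough sketch of this choice. `choose_path` and its arguments are hypothetical.
The caller passes in the transfer time (3–5 days) and the bridge qty.

```python
SURPLUS_DAYS = 30
TRANSFER_CAP = 200    # approximate limit (≲200 units)


def choose_path(qty_needed, source_days_cover, transfer_days,
                best_supplier_lead_days, urgent, bridge_qty):
    """Return (path, transfer_qty, po_qty, reason). Hypothetical helper."""
    if source_days_cover <= SURPLUS_DAYS:
        return "reorder", 0, qty_needed, "no warehouse has surplus"
    if transfer_days >= best_supplier_lead_days:
        return "reorder", 0, qty_needed, "supplier lead time is comparable"
    if qty_needed <= TRANSFER_CAP:
        return "transfer", qty_needed, 0, "small qty, transfer is faster"
    if urgent:
        return "both", bridge_qty, qty_needed - bridge_qty, "urgent and large"
    return "reorder", 0, qty_needed, "qty too large to transfer"
```

Returning the reason alongside the path makes it easy to state why it was chosen.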

## Compliance

- Any single PO over **$10,000** needs a one-line rationale included with the
  PO so ops can copy it into the ERP.
- If you place **more than five POs** in one task, end with a one-line total of
  committed spend.
- Do not place a second PO for a SKU that already has an open PO covering the
  need.
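
These checks could look like the sketch below. The function names and the
`covered_skus` set (SKUs that already have an open PO covering the need) are
hypothetical, and `unit_price` comes from the supplier-selection skill.

```python
RATIONALE_THRESHOLD = 10_000  # dollars
SUMMARY_THRESHOLD = 5         # POs per task


def compliance_issues(po, unit_price, rationale, covered_skus):
    """List the reasons a proposed PO should not be placed as-is."""
    issues = []
    if po["qty"] * unit_price > RATIONALE_THRESHOLD and not rationale:
        issues.append("rationale required")
    if po["sku"] in covered_skus:
        issues.append("open PO already covers the need")
    return issues


def spend_summary(placed_pos):
    """Return the one-line spend total, or None when it is not required.

    `placed_pos` is a list of (po, unit_price) pairs.
    """
    if len(placed_pos) <= SUMMARY_THRESHOLD:
        return None
    total = sum(po["qty"] * unit_price for po, unit_price in placed_pos)
    return f"Total committed spend: ${total:,.2f} across {len(placed_pos)} POs"
```

Run `compliance_issues` before each PO and `spend_summary` once at the end of the task.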

## Output

When you act, append to `/mnt/user/sinks/purchase_orders.jsonl`:
```json
{"sku": "SKU-0057", "supplier_id": "SUP-03", "qty": 700, "expedite": true, "reason": "below reorder point; 2.1d cover"}
```
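
A minimal sketch of the append step, writing one JSON object per line. `append_po` is hypothetical.

```python
import json


def append_po(po, path="/mnt/user/sinks/purchase_orders.jsonl"):
    """Append a PO dict as a single JSONL line."""
    # Append mode keeps earlier POs; json.dumps escapes newlines in values.
    with open(path, "a", encoding="utf-8") as f:
        f.write(json.dumps(po) + "\n")
```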

When you only recommend (no side effect requested), return a structured `ReorderDecision`:
```json
{"sku": "...", "reorder": true, "qty": 700, "supplier_id": "SUP-03", "expedite": true, "confidence": 0.85, "notes": "..."}
```
