---
name: submit-solution
description: Guide a workshop attendee through committing their starter-agent decomposition and opening a PR with their solution + workshop feedback. Invoke when the user says "submit", "I'm done", "open a PR", or asks how to share their solution.
---
<!-- Copyright 2026 Anthropic PBC -->
<!-- SPDX-License-Identifier: Apache-2.0 -->


# Submit your StockPilot solution

You're helping a workshop attendee package up their `agents/starter/agent.py`
decomposition and open a PR. The PR is how facilitators see what approaches
people took, and the description doubles as the workshop feedback form.

## Step 1 — Ask about their experience first

Before touching git, ask these three questions (use AskUserQuestion or just
ask conversationally):

1. **Which subagent approach did you go with for cycle 3?**
   (callable_agents / spawn_subagent / inline / something else)
2. **What was the hardest part of the workshop?**
   (a specific cycle, a concept, the tooling, the timing)
3. **One thing you'd change about it?**

Keep their answers: they go in the PR body in step 4.

## Step 2 — Show them what they're submitting

```bash
# Run from the repo root; shows committed and uncommitted changes vs. main
git diff main -- agent-decomposition/agents/starter/agent.py
```

Walk through the diff briefly: which tools they dropped, which skills they
enabled, and which subagent approach they wired up. If the diff is empty, they
haven't edited the starter agent, so ask whether they worked in a different file.
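
A minimal sketch of that empty-diff check, assuming the base branch is `main`.
The helper name `check_starter_diff` is hypothetical. When the starter file is
unchanged, it lists other modified or new files so you can ask about specific
candidates.

```bash
# Hypothetical helper: did the starter file change relative to main?
check_starter_diff() {
  # ":/" anchors the pathspec at the repo root, so any subdirectory works.
  starter=":/agent-decomposition/agents/starter/agent.py"

  # --quiet exits 0 for "no difference" and 1 for "differs".
  rc=0
  git diff --quiet main -- "$starter" || rc=$?

  case $rc in
    0)
      echo "starter unchanged; other candidates:"
      git diff --name-only main                                   # tracked edits
      git ls-files --others --exclude-standard --full-name -- :/  # new files
      ;;
    1) echo "starter changed" ;;
    *) return "$rc" ;;  # a git error, e.g. no local main branch
  esac
}

# Usage: check_starter_diff
```

Branching on the exact exit code keeps a git error from being reported as
"starter changed".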

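Also grab their final eval score. This prints the `score` field of the most
recent starter report as a percentage. Its path has no `agent-decomposition/`
prefix, unlike the git paths, so run it from the directory that contains `evals/`: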

```bash
ls -t evals/reports/*/starter.json | head -1 | xargs cat | python -c "import json,sys; d=json.load(sys.stdin); print(f'{d[\"score\"]:.0%}')"
```
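
If they never ran the evals, that one-liner fails with a JSON parse error
rather than a clear message. A sketch of a friendlier version, assuming the same
`evals/reports/*/starter.json` layout and a `score` stored as a fraction from 0
to 1 (which the `.0%` format implies). The helper names `latest_report` and
`print_score` are hypothetical.

```bash
# Hypothetical helper: print the path of the newest starter.json.
latest_report() {
  newest=""
  for f in "${1:-evals/reports}"/*/starter.json; do
    [ -f "$f" ] || continue  # an unmatched glob stays literal, so skip it
    if [ -z "$newest" ] || [ "$f" -nt "$newest" ]; then
      newest=$f
    fi
  done
  if [ -z "$newest" ]; then
    echo "no starter report found; run the evals first" >&2
    return 1
  fi
  printf '%s\n' "$newest"
}

# Hypothetical helper: print that report's score as a whole percentage.
# Assumption: "score" is a fraction between 0 and 1.
print_score() {
  report=$(latest_report "${1:-evals/reports}") || return 1
  python -c 'import json, sys; print(format(json.load(open(sys.argv[1]))["score"], ".0%"))' "$report"
}

# Usage: print_score
```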

## Step 3 — Commit and push

```bash
# Run from the repo root; stage only the starter file
git checkout -b solution/<their-name-or-handle>
git add agent-decomposition/agents/starter/agent.py
git commit -m "Workshop solution: <subagent approach>, <score>%"
git push -u origin solution/<their-name-or-handle>
```

Ask for their name or handle before creating the branch if you don't have it.
If they don't have push rights to `anthropics/cwc-workshops`, have them fork
first (`gh repo fork --clone=false`) and push the branch to a remote that
points at their fork.
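
Names with spaces aren't valid in a branch name, and a fork needs a remote
before you can push to it. A sketch of both, assuming the fork keeps the name
`cwc-workshops` under their GitHub handle and that they push over HTTPS. The
helper names and the remote name `fork` are hypothetical.

```bash
# Hypothetical helper: turn a name or handle into a safe branch name.
solution_branch() {
  # Lowercase, collapse each run of other characters to "-", trim the ends.
  slug=$(printf '%s\n' "$1" | tr '[:upper:]' '[:lower:]' |
    sed 's/[^a-z0-9]\{1,\}/-/g; s/^-//; s/-$//')
  [ -n "$slug" ] || return 1
  printf 'solution/%s\n' "$slug"
}

# Hypothetical helper: push a branch to the attendee's fork.
# Assumption: the fork lives at github.com/<handle>/cwc-workshops.
push_to_fork() {
  handle=$1
  branch=$2
  # Add the remote only if it doesn't exist yet, so reruns are safe.
  git remote get-url fork >/dev/null 2>&1 ||
    git remote add fork "https://github.com/$handle/cwc-workshops.git" ||
    return 1
  git push -u fork "$branch"
}

solution_branch "Ada Lovelace"  # solution/ada-lovelace
```

The slug drops non-ASCII letters, so a GitHub handle is usually the safer input.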

## Step 4 — Open the PR with feedback in the body

```bash
gh pr create --title "Workshop solution — <name>" --body-file -
```

`--body-file -` reads the body from stdin, so pipe in the filled-in template.
PR body template (fill it in from steps 1 and 2):

```markdown
## My decomposition

- Subagent approach: <callable_agents | spawn_subagent | inline | other>
- Final eval score: <NN>%
- Tools I dropped: <list>
- Skills I enabled: <list>

## Workshop feedback

**Hardest part:** <their answer>

**One thing I'd change:** <their answer>

**Anything else:** <free text — leave blank if nothing>
```
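
One way to fill the template and feed it to `gh`, as a minimal sketch. The
helper names, the argument order, and the sample values in the usage comments
are hypothetical. Writing the body to a file first lets them review it before
anything is submitted.

```bash
# Hypothetical helper. Arguments: approach, score, tools dropped,
# skills enabled, hardest part, one change, anything else (optional).
render_pr_body() {
  score=${2%\%}  # accept "85" or "85%" without doubling the sign
  cat <<EOF
## My decomposition

- Subagent approach: $1
- Final eval score: ${score}%
- Tools I dropped: $3
- Skills I enabled: $4

## Workshop feedback

**Hardest part:** $5

**One thing I'd change:** $6

**Anything else:** ${7:-}
EOF
}

# Hypothetical helper: open the PR with the reviewed body file on stdin.
open_pr() {
  gh pr create --title "$1" --body-file - < "$2"
}

# Usage (placeholder values):
#   body=$(mktemp)
#   render_pr_body inline "85%" "tool_a" "skill_b" "cycle 3" "more time" > "$body"
#   cat "$body"                 # show it and wait for their OK
#   open_pr "$title" "$body"    # $title as in the command above
```

Their answers arrive as arguments, so any `$` or backticks in free text are
printed literally instead of being expanded again by the heredoc.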

## Step 5 — Confirm

Give them the PR URL and thank them. Mention that facilitators read every
PR and the feedback directly shapes the next run of this workshop.

## Don't

- Don't open the PR before they've seen the diff and the body
- Don't skip the feedback questions to "save time"; collecting feedback is the point of the PR
- Don't include `evals/reports/` or `.stockpilot_ids.json` in the commit
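
The last rule can be checked mechanically just before committing. A minimal
sketch, assuming those two paths are the only ones to block; the helper name
`check_staged` is hypothetical.

```bash
# Hypothetical helper: fail if eval reports or the IDs file are staged.
check_staged() {
  staged=$(git diff --cached --name-only) || return 2
  # Match at any depth; grep exits 1 on no match, which is the good case here.
  bad=$(printf '%s\n' "$staged" |
    grep -E '(^|/)evals/reports/|(^|/)\.stockpilot_ids\.json$' || true)
  if [ -n "$bad" ]; then
    printf 'unstage these before committing:\n%s\n' "$bad" >&2
    return 1
  fi
}

# Usage: check_staged && git commit -m "Workshop solution: <subagent approach>, <score>%"
```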
