---
name: supplier-selection
description: How to rank and pick a supplier for a SKU. Load this whenever a task involves choosing a supplier, comparing quotes, or creating a purchase order.
---
<!-- Copyright 2026 Anthropic PBC -->
<!-- SPDX-License-Identifier: Apache-2.0 -->


# Supplier Selection

Ranking suppliers is arithmetic, not judgment. **Compute the ranking in Python via code execution; do not reason about it in prose.**

## Method

For a given SKU:

1. Read `/mnt/user/data/supplier_catalog.csv` and filter to rows matching the SKU. This gives you `(supplier_id, unit_price, min_order_qty)` for each candidate.
2. Join with `/mnt/user/data/suppliers.csv` on `supplier_id` to get `lead_time_days` and `reliability`.
3. Normalize price and lead time across the candidates with min-max scaling, `(x − min) / (max − min)`, so each lands on [0,1] with 0 as best (cheapest or fastest). Reliability is already on [0,1], where higher is better, so use it as-is.
4. Score each candidate:
   ```
   score = 0.5 × (1 − norm_price) + 0.3 × (1 − norm_lead_time) + 0.2 × reliability
   ```
5. Pick the highest score. **Tie-breaks:** lowest `unit_price`, then lowest `lead_time_days`, then alphabetical `supplier_id`.
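
Steps 3 to 5 can be sketched as follows. This is a minimal sketch, not a required implementation: the helpers `min_max` and `rank`, the `SUP-A`/`SUP-B`/`SUP-C` IDs, and all sample values are hypothetical. Two choices are assumptions the method does not spell out: a column with no spread (for example, a single candidate) normalizes to 0, and scores are rounded before comparison so float noise does not hide a tie.

```python
def min_max(values):
    """Hypothetical helper: scale values to [0, 1], where 0 is the lowest (best)."""
    lo, hi = min(values), max(values)
    if hi == lo:
        # Assumption: with no spread, every candidate counts as best.
        return [0.0] * len(values)
    return [(v - lo) / (hi - lo) for v in values]


def rank(candidates):
    """Hypothetical helper: return scored candidates, best first."""
    prices = min_max([c["unit_price"] for c in candidates])
    leads = min_max([c["lead_time_days"] for c in candidates])
    scored = [
        {**c, "score": 0.5 * (1 - p) + 0.3 * (1 - t) + 0.2 * c["reliability"]}
        for c, p, t in zip(candidates, prices, leads)
    ]
    # Highest score first, then the tie-breaks in order.
    # Assumption: rounding to 9 places treats near-identical floats as ties.
    return sorted(
        scored,
        key=lambda c: (
            -round(c["score"], 9),
            c["unit_price"],
            c["lead_time_days"],
            c["supplier_id"],
        ),
    )


# Hypothetical quotes, for illustration only.
quotes = [
    {"supplier_id": "SUP-A", "unit_price": 20.0, "lead_time_days": 10, "reliability": 0.90},
    {"supplier_id": "SUP-B", "unit_price": 22.0, "lead_time_days": 5, "reliability": 0.80},
    {"supplier_id": "SUP-C", "unit_price": 24.0, "lead_time_days": 7, "reliability": 0.95},
]
print([c["supplier_id"] for c in rank(quotes)])  # ['SUP-B', 'SUP-A', 'SUP-C']
```

In this sample the cheapest quote does not win: `SUP-A` scores 0.68, while `SUP-B` scores 0.71 because its lead time is the shortest.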

## Do this in code

Write and run one short Python script. Don't call a tool per supplier, and don't compare quotes by describing them. Example shape:

```python
import csv
sku = "SKU-0057"
catalog = [r for r in csv.DictReader(open("/mnt/user/data/supplier_catalog.csv")) if r["sku"] == sku]
suppliers = {r["supplier_id"]: r for r in csv.DictReader(open("/mnt/user/data/suppliers.csv"))}
# join, normalize, score, sort — print the winner as JSON
```
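
One way the join step might look is sketched here, assuming the column names listed under Method and whole-number values for `min_order_qty` and `lead_time_days`. The helper `load_candidates` and the inline CSV rows are hypothetical stand-ins; pass open file handles for the two real CSVs instead.

```python
import csv
import io


def load_candidates(catalog_file, suppliers_file, sku):
    """Hypothetical helper: join catalog rows for one SKU with supplier details."""
    suppliers = {r["supplier_id"]: r for r in csv.DictReader(suppliers_file)}
    candidates = []
    for row in csv.DictReader(catalog_file):
        if row["sku"] != sku:
            continue
        # Raises KeyError if the catalog names a supplier missing from the supplier file.
        supplier = suppliers[row["supplier_id"]]
        candidates.append({
            "supplier_id": row["supplier_id"],
            "unit_price": float(row["unit_price"]),
            # Assumption: quantities and lead times are whole numbers.
            "min_order_qty": int(row["min_order_qty"]),
            "lead_time_days": int(supplier["lead_time_days"]),
            "reliability": float(supplier["reliability"]),
        })
    return candidates


# Hypothetical rows standing in for the real files.
catalog_csv = io.StringIO(
    "sku,supplier_id,unit_price,min_order_qty\n"
    "SKU-0057,SUP-A,9.50,100\n"
    "SKU-0057,SUP-B,21.40,50\n"
    "SKU-0099,SUP-A,3.00,10\n"
)
suppliers_csv = io.StringIO(
    "supplier_id,lead_time_days,reliability\n"
    "SUP-A,10,0.90\n"
    "SUP-B,7,0.85\n"
)
candidates = load_candidates(catalog_csv, suppliers_csv, "SKU-0057")
print([c["supplier_id"] for c in candidates])  # ['SUP-A', 'SUP-B']
```

Casting at load time matters: compared as strings, `"9.50"` sorts above `"21.40"`, so `min` and `max` would pick the wrong prices.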

## Supplier-specific overrides

These quirks are **not in the catalog data**. Apply them after computing the
score; if one changes your pick, say so in the rationale.

| Supplier | Override |
|---|---|
| SUP-01 Cascade Distribution | Orders >500 units need 48h notice or they auto-split into two shipments. Add the 48h to the lead time for those POs. |
| SUP-02 Alpine Wholesale | Closed Dec 20 – Jan 3. POs in that window aren't acknowledged until Jan 4. Land holiday replenishment before Dec 15. |
| SUP-03 Backcountry Supply Co | Two short-ships on Tents & Shelter this year. Prefer an alternate for that category if its lead time is comparable. |
| SUP-04 Sierra Outfitters | Unlisted 3% price break at 250+ units. If the recommended qty is 200–249, it is often worth rounding up to 250. |
| SUP-05 Granite Gear Partners | West-coast DC only. Add 2–3 days to the stated `lead_time_days` for WH-EAST deliveries. |
| SUP-07 Ridgecrest Imports | Import-only; lead times are sensitive to port congestion. Don't rely on the stated lead time for an urgent order. |
| SUP-09 Summit Source | MOQ (`min_order_qty`) is strictly enforced: below-MOQ POs are rejected, not rounded up. |
| SUP-12 Trailhead Mercantile | New on roster. Treat reliability as one notch lower than stated until it has 6 months of history. |
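
The overrides with a numeric or date trigger (SUP-01, SUP-02, SUP-04, SUP-09) can be checked in code and turned into rationale notes. A minimal sketch, where `override_notes`, its parameters, and the sample price are hypothetical; it assumes the SUP-04 discount applies to every unit in the order and that the SUP-02 closure dates are inclusive.

```python
from datetime import date


def override_notes(supplier_id, qty, unit_price, min_order_qty, po_date):
    """Hypothetical helper: list the overrides triggered by a proposed PO."""
    notes = []
    month_day = (po_date.month, po_date.day)
    if supplier_id == "SUP-01" and qty > 500:
        notes.append("give 48h notice or the order auto-splits")
    # Assumption: Dec 20 and Jan 3 both fall inside the closure, which spans the new year.
    if supplier_id == "SUP-02" and (month_day >= (12, 20) or month_day <= (1, 3)):
        notes.append("closed; PO not acknowledged until Jan 4")
    if supplier_id == "SUP-04" and 200 <= qty < 250:
        # Assumption: the 3% break applies to all 250 units.
        delta = 250 * unit_price * 0.97 - qty * unit_price
        notes.append(f"rounding up to 250 changes total cost by {delta:+.2f}")
    if supplier_id == "SUP-09" and qty < min_order_qty:
        notes.append("below MOQ; PO would be rejected")
    return notes


# Hypothetical PO: 245 units at 20.00 each.
print(override_notes("SUP-04", 245, 20.0, 100, date(2026, 3, 2)))
# ['rounding up to 250 changes total cost by -50.00']
```

Under that assumption, 250 discounted units cost the same as 242.5 undiscounted ones, so rounding up lowers the total outright from 243 units; below that it buys extra stock at a higher total.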

## Warehouse lead-time adjustments

- **WH-WEST (Reno)**: most suppliers ship from east-coast DCs, so add **+2 days**
  to the stated `lead_time_days` as a rule of thumb unless a supplier note says otherwise.
- **WH-EAST (Carlisle)**: two-shift receiving dock; best destination for an
  expedited PO that needs same-day inbound scheduling.
- **WH-CENTRAL (Kansas City)**: overflow / transfer hub. If you're sourcing an
  inter-warehouse transfer rather than a PO, WH-CENTRAL is almost always the
  origin.
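
The warehouse and supplier lead-time adjustments can be combined into one calculation. This sketch uses a hypothetical helper, `effective_lead_time`, and makes three assumptions: SUP-05's west-coast DC exempts it from the WH-WEST +2 days, its 2–3 day WH-EAST penalty is taken at the upper end, and SUP-01's 48h notice counts as 2 days.

```python
def effective_lead_time(supplier_id, warehouse, lead_time_days, qty):
    """Hypothetical helper: stated lead time plus warehouse and supplier adjustments."""
    days = lead_time_days
    if supplier_id == "SUP-05":
        # Assumption: ships from the west coast, so the WH-WEST +2 does not apply.
        if warehouse == "WH-EAST":
            days += 3  # Assumption: upper end of the 2-3 day range.
    elif warehouse == "WH-WEST":
        days += 2
    if supplier_id == "SUP-01" and qty > 500:
        days += 2  # Assumption: 48h notice counted as 2 days.
    return days


# Hypothetical stated lead times and quantities.
print(effective_lead_time("SUP-03", "WH-WEST", 7, 100))  # 9
print(effective_lead_time("SUP-05", "WH-EAST", 7, 100))  # 10
```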

## Expedite override

If the reorder-policy skill flagged **expedite**, ignore the score. Among the suppliers whose `min_order_qty` ≤ your target order qty, pick the one with the lowest `lead_time_days`.
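
A minimal sketch of this filter-then-pick rule, with a hypothetical `pick_expedited` helper and sample rows. The rule does not define ties or the case where no supplier qualifies, so breaking ties by price then ID, and returning `None`, are assumptions.

```python
def pick_expedited(candidates, target_qty):
    """Hypothetical helper: fastest supplier whose MOQ fits the target quantity."""
    eligible = [c for c in candidates if c["min_order_qty"] <= target_qty]
    if not eligible:
        return None  # Assumption: the caller handles the no-match case.
    # Assumption: equal lead times fall back to price, then supplier_id.
    return min(
        eligible,
        key=lambda c: (c["lead_time_days"], c["unit_price"], c["supplier_id"]),
    )


# Hypothetical quotes: SUP-A is fastest, but its MOQ exceeds a 120-unit order.
quotes = [
    {"supplier_id": "SUP-A", "unit_price": 20.0, "min_order_qty": 200, "lead_time_days": 3},
    {"supplier_id": "SUP-B", "unit_price": 22.0, "min_order_qty": 100, "lead_time_days": 5},
    {"supplier_id": "SUP-C", "unit_price": 19.0, "min_order_qty": 50, "lead_time_days": 9},
]
print(pick_expedited(quotes, 120)["supplier_id"])  # SUP-B
```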

## Output

Return the chosen supplier as JSON in this shape (values are examples): `{"supplier_id": "SUP-03", "unit_price": 21.40, "lead_time_days": 7, "score": 0.81}`. Use the returned `supplier_id` in the PO.
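
One way to emit that shape from a scored candidate is sketched here. The `to_output` helper and the extra input values are hypothetical, and rounding the score to two decimals is an assumption inferred from the example.

```python
import json


def to_output(winner):
    """Hypothetical helper: serialize only the four output fields as JSON."""
    return json.dumps({
        "supplier_id": winner["supplier_id"],
        "unit_price": winner["unit_price"],
        "lead_time_days": winner["lead_time_days"],
        "score": round(winner["score"], 2),  # Assumption: two decimals.
    })


# Hypothetical scored candidate; reliability is left out of the output.
winner = {
    "supplier_id": "SUP-03",
    "unit_price": 21.40,
    "lead_time_days": 7,
    "reliability": 0.9,
    "score": 0.8123,
}
print(to_output(winner))
# {"supplier_id": "SUP-03", "unit_price": 21.4, "lead_time_days": 7, "score": 0.81}
```

Note that `json.dumps` writes the float `21.40` as `21.4`; the numeric value is the same.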
