---
name: weekly-report
description: Structure and data sources for the weekly inventory report. Load this when the task is "weekly report", "Monday report", or "summarize inventory status".
---
<!-- Copyright 2026 Anthropic PBC -->
<!-- SPDX-License-Identifier: Apache-2.0 -->


# Weekly Inventory Report

Generate the report by **writing one Python script via code execution** that reads the CSVs and emits markdown. Do not make per-SKU tool calls.

## Structure

```markdown
# Inventory Report — {{warehouse or "All Warehouses"}} — week of {{date}}

## Stockouts (on_hand = 0)
| SKU | Product | Warehouse | Days out |
|---|---|---|---|
...

## Low Stock (below reorder point)
| SKU | On hand | Reorder pt | Days cover | Action |
|---|---|---|---|---|
...top 15 by urgency (lowest days_cover first)...

## Open POs
| PO | SKU | Qty | Supplier | ETA |
|---|---|---|---|---|
...from /mnt/user/sinks/purchase_orders.jsonl...

## Forecast Risk
SKUs where promo_next_month=1 or is_seasonal=1 and on_hand < 14d cover.
One line each: SKU, reason, recommended action.
```
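
A minimal sketch of the row selection behind the Low Stock and Forecast Risk sections, plus a table renderer. The helper names, the `sku` key, and the sample rows are hypothetical. It also assumes stockouts are left out of Low Stock (they have their own section) and that the 14-day cover limit applies to both promo and seasonal SKUs.

```python
def md_table(headers, rows):
    """Render a markdown table: header row, separator row, then data rows."""
    lines = ["| " + " | ".join(headers) + " |", "|" + "---|" * len(headers)]
    lines += ["| " + " | ".join(str(cell) for cell in row) + " |" for row in rows]
    return "\n".join(lines)


def low_stock(items, limit=15):
    """Items below reorder point, lowest days_cover first, capped at `limit`."""
    # Assumption: on_hand == 0 is reported under Stockouts, not here.
    # `reorder_point` comes from products.csv.
    below = [i for i in items if 0 < i["on_hand"] < i["reorder_point"]]
    return sorted(below, key=lambda i: i["days_cover"])[:limit]


def forecast_risk(items, cover_days=14):
    """Promo or seasonal items with less than `cover_days` of cover."""
    # Assumption: the cover limit applies to both flags, hence the parentheses.
    return [
        i for i in items
        if (i["promo_next_month"] == 1 or i["is_seasonal"] == 1)
        and i["days_cover"] < cover_days
    ]


# Hypothetical rows, for illustration only.
items = [
    {"sku": "B-2", "on_hand": 40, "reorder_point": 50, "days_cover": 8.0,
     "promo_next_month": 0, "is_seasonal": 0},
    {"sku": "A-1", "on_hand": 10, "reorder_point": 50, "days_cover": 2.0,
     "promo_next_month": 1, "is_seasonal": 0},
    {"sku": "C-3", "on_hand": 200, "reorder_point": 50, "days_cover": 40.0,
     "promo_next_month": 1, "is_seasonal": 0},
]
print(md_table(
    ["SKU", "On hand", "Reorder pt", "Days cover"],
    [[i["sku"], i["on_hand"], i["reorder_point"], i["days_cover"]]
     for i in low_stock(items)],
))
```

The parentheses in `forecast_risk` matter: Python binds `and` tighter than `or`, so without them a well-stocked promo SKU such as `C-3` would be flagged.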

## Operating cadence (which report is being asked for)

| Cadence | Trigger phrasing | Contents |
|---|---|---|
| **Daily** | "run the check", "the sweep" | Low-stock list with action taken per SKU; one summary notification at the end. |
| **Weekly** (Mon) | "the report", "weekly review" | Per warehouse: top concerns, **open POs aging past their lead time**, SKUs below their reorder point for more than 5 business days. |
| **Monthly** | "supplier review" | Suppliers whose on-time rate slipped; SKUs whose primary supplier may need changing. |
| **Ad hoc** | anything else | Scope to what was asked. |

If the request doesn't name a cadence, infer it from the wording. The template
under **Structure** above is the **weekly** format; for daily, drop the Open POs
and Forecast Risk sections and lead with the actions taken.
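
One way to express that routing, assuming a plain substring match is good enough as a first pass. The function names, the `Actions Taken` heading, the match order, and treating this skill's load phrases as weekly triggers are all assumptions.

```python
# Checked in order. Assumption: the generic weekly phrases go last so that
# "the report for the supplier review" resolves to monthly.
TRIGGERS = {
    "monthly": ("supplier review",),
    "daily": ("run the check", "the sweep"),
    "weekly": (
        "the report", "weekly review",
        # Assumption: the skill's load phrases also mean the weekly format.
        "weekly report", "monday report", "summarize inventory status",
    ),
}
WEEKLY_SECTIONS = ["Stockouts", "Low Stock", "Open POs", "Forecast Risk"]


def infer_cadence(request):
    """Return the first cadence whose trigger phrase appears in the request."""
    text = request.lower()
    for cadence, phrases in TRIGGERS.items():
        if any(phrase in text for phrase in phrases):
            return cadence
    return "ad hoc"


def sections_for(cadence):
    """Section order for template-based cadences; None for the others."""
    if cadence == "weekly":
        return list(WEEKLY_SECTIONS)
    if cadence == "daily":
        kept = [s for s in WEEKLY_SECTIONS if s not in ("Open POs", "Forecast Risk")]
        return ["Actions Taken"] + kept  # hypothetical heading for the lead section
    return None  # monthly and ad hoc are not built from the weekly template


print(sections_for(infer_cadence("Please run the check")))
# → ['Actions Taken', 'Stockouts', 'Low Stock']
```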

## Aging-PO check (weekly only)

For each open PO, compare the days elapsed since it was placed to the supplier's
`lead_time_days`. List any PO where elapsed > `lead_time_days` as **aging**, with
the supplier and days overdue (elapsed minus lead time) so ops can follow up.

## Data sources

- Stockouts & low stock: latest-date rows from `/mnt/user/data/stock_levels.csv` joined with `/mnt/user/data/products.csv`
- Days of cover: `on_hand / avg_daily_sales` (last 14d from `/mnt/user/data/sales_history.csv`)
- Open POs: `/mnt/user/sinks/purchase_orders.jsonl`
- Forecast risk: `/mnt/user/data/products.csv` flags + days-of-cover from above
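
The latest-date filter and the days-of-cover calculation can be sketched as follows. The `date` and `sku` column names, ISO-formatted dates, per-SKU (not per-warehouse) sales totals, and infinite cover for SKUs with no recent sales are assumptions.

```python
import math
from collections import defaultdict
from datetime import date, timedelta


def latest_rows(stock_rows):
    """Keep only the rows from the most recent snapshot date."""
    # Assumption: YYYY-MM-DD strings, which sort chronologically as text.
    latest = max(row["date"] for row in stock_rows)
    return [row for row in stock_rows if row["date"] == latest]


def avg_daily_sales(sales_rows, as_of, window=14):
    """Average units sold per day, by SKU, over the `window` days ending at `as_of`."""
    start = as_of - timedelta(days=window)
    totals = defaultdict(float)
    for row in sales_rows:
        if start < date.fromisoformat(row["date"]) <= as_of:
            totals[row["sku"]] += float(row["units_sold"])
    # Divide by the full window so days without a sales row count as zero.
    return {sku: total / window for sku, total in totals.items()}


def days_of_cover(on_hand, avg_sales):
    """on_hand / avg_daily_sales; assumed infinite when nothing sold."""
    return on_hand / avg_sales if avg_sales > 0 else math.inf


# Hypothetical data: 5 units a day for 20 days, of which the last 14 count.
as_of = date(2026, 1, 19)
sales = [
    {"date": (as_of - timedelta(days=n)).isoformat(), "sku": "A-1", "units_sold": "5"}
    for n in range(20)
]
avg = avg_daily_sales(sales, as_of)
print(days_of_cover(35, avg.get("A-1", 0)))  # → 7.0
```

Returning infinity avoids a division by zero and sorts non-selling SKUs to the bottom of the urgency ranking.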

## Do this in code

The CSVs are large (`stock_levels.csv` is ~67k rows). Write a single script that loads each file once, computes every section, and prints the markdown. Don't page through the data with tool calls; that is exactly the pattern this skill replaces.
